# Asana

[Asana](https://asana.com) is a work management platform for tasks, projects, and goals. This plugin connects Claude Code to Asana's **V2 MCP server** so you can create and manage tasks, search projects, update assignments, and track progress directly from your terminal.

> **Migrating from V1?** The V1 beta server (`https://mcp.asana.com/sse`) is deprecated and shuts down on **Wed 5 Aug 2026**. The V2 server does **not** support Dynamic Client Registration (DCR), so there is no zero-config connect: each user must bring their own Asana OAuth app. Follow the setup below (or run `/asana-setup`).
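
If you are not sure whether you still have a V1 entry, a quick check might look like this minimal sketch. The helper name `find_asana_v1` is hypothetical, and it assumes `claude mcp list` prints each server's URL.

```bash
# Hypothetical helper: print any configured MCP server that still points at V1.
# Assumption: `claude mcp list` includes each server's URL in its output.
find_asana_v1() {
  # -F matches the URL literally; grep exits non-zero when nothing matches.
  claude mcp list | grep -F 'https://mcp.asana.com/sse'
}
```

If `find_asana_v1` prints a line, you can likely remove that entry with `claude mcp remove <name>` before adding the V2 server.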

## Setup

You only need to do this once. The fastest path is to run **`/asana-setup`** inside Claude Code and follow the printed steps. To set it up manually instead:

### 1. Create an Asana OAuth app

1. Go to the [Asana developer console](https://app.asana.com/0/my-apps).
2. Create a new app.
3. Under **OAuth**, add this exact **Redirect URL**:

   ```
   http://localhost:8080/callback
   ```

   (This is Claude Code's local OAuth callback. It uses `localhost` by design: Claude Code runs on your machine and catches the authorization code on a local listener. The port in this URL must match the `--callback-port` you use below.)
4. Copy your **Client ID** and **Client Secret**.
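
Because the callback needs a local listener, it can help to check that port `8080` is free before you register it. A minimal sketch, assuming `bash` is installed with its `/dev/tcp` redirection available; the helper name `port_in_use` is hypothetical.

```bash
# Hypothetical helper: succeed if something accepts TCP connections on the port.
# Assumption: bash supports /dev/tcp; `bash -c` lets this run from zsh too.
port_in_use() {
  bash -c 'exec 3<>"/dev/tcp/localhost/$1"' _ "$1" 2>/dev/null
}

if port_in_use 8080; then
  echo "Port 8080 is taken: pick another port for the redirect URL."
else
  echo "Port 8080 looks free."
fi
```

This only reflects the moment you run it; another process could still claim the port before you authenticate.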

### 2. Add the Asana V2 server to Claude Code

Run this in your terminal, not inside a Claude Code session, because you enter the secret at a hidden prompt:

```bash
claude mcp add --transport http \
  --client-id YOUR_CLIENT_ID --client-secret \
  --callback-port 8080 \
  asana https://mcp.asana.com/v2/mcp
```

- Replace `YOUR_CLIENT_ID` with the Client ID from step 1.
- `--client-secret` with no value makes Claude Code prompt for the secret and store it securely in your OS keychain (never on disk).
- `--callback-port 8080` must match the port in the redirect URL you registered.
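
If you need a port other than `8080`, one way to keep the redirect URL and `--callback-port` in sync is to derive both from a single value. This sketch wraps the same command; the function name `add_asana_v2` and its arguments are hypothetical.

```bash
# Hypothetical wrapper around the `claude mcp add` command from this step.
add_asana_v2() {
  local client_id="${1:?usage: add_asana_v2 CLIENT_ID [PORT]}"
  local port="${2:-8080}" # Defaults to the port used in this guide.

  # Show the redirect URL that must be registered in the Asana app.
  echo "Redirect URL: http://localhost:${port}/callback"

  # --client-secret takes no value, so the secret is entered at a prompt.
  claude mcp add --transport http \
    --client-id "$client_id" --client-secret \
    --callback-port "$port" \
    asana https://mcp.asana.com/v2/mcp
}
```

For example, `add_asana_v2 YOUR_CLIENT_ID 9090` expects `http://localhost:9090/callback` to be registered in your Asana app.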

### 3. Authenticate and verify

1. The next time the `asana` server is used, Claude Code opens your browser for Asana consent. Approve it.
2. Confirm the connection by running this inside Claude Code:

   ```
   /mcp
   ```

   You should see `asana` listed as **connected**.
3. Try it: ask Claude Code to "list my Asana workspaces" or "show my assigned tasks."
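
You can also check from your terminal which endpoint the `asana` entry points at. A rough sketch, assuming `claude mcp get asana` prints the server URL and exits non-zero when no such server exists; the helper name `asana_endpoint` is hypothetical.

```bash
# Hypothetical helper: report which Asana endpoint the `asana` entry uses.
# Assumption: `claude mcp get` prints the URL and fails for unknown servers.
asana_endpoint() {
  local details
  if ! details="$(claude mcp get asana 2>/dev/null)"; then
    echo "not registered"
    return 1
  fi

  # Match on the endpoint URLs anywhere in the command output.
  case "$details" in
    *https://mcp.asana.com/v2/mcp*) echo "V2" ;;
    *https://mcp.asana.com/sse*) echo "V1 (deprecated)" ;;
    *) echo "unknown endpoint" ;;
  esac
}
```

This checks the registration only; use `/mcp` to confirm that authentication succeeded.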

## Example usage

Ask Claude Code to:

- "Create an Asana task in the Backend project titled 'Fix login bug' assigned to me."
- "What are my Asana tasks due this week?"
- "Search Asana for projects about onboarding."

## Troubleshooting

- **`invalid_redirect_uri`**: the redirect URL in your Asana app must match `--callback-port` exactly. With the default setup, that means `http://localhost:8080/callback` and `--callback-port 8080`. If you use a different port, register `http://localhost:<PORT>/callback` to match.
- **`invalid_client`**: double-check the Client ID and re-enter the Client Secret (run `claude mcp remove asana`, then re-run the `claude mcp add` command from step 2).
- **Auth server / DCR errors**: V2 does not support Dynamic Client Registration, so you must supply a pre-registered `--client-id` and `--client-secret` as shown above.
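
For `invalid_redirect_uri`, small differences such as a trailing slash or `127.0.0.1` instead of `localhost` are easy to miss by eye. This sketch assumes an exact string comparison; the helper name `check_redirect` is hypothetical.

```bash
# Hypothetical helper: compare the registered redirect URL with the one
# implied by --callback-port. Assumption: the match must be exact.
check_redirect() {
  local registered="$1"
  local expected="http://localhost:$2/callback"

  if [ "$registered" = "$expected" ]; then
    echo "ok"
  else
    echo "mismatch: expected $expected"
    return 1
  fi
}
```

Paste the URL from the Asana developer console as the first argument, for example `check_redirect 'http://localhost:8080/callback' 8080`.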

## Documentation

- [Integrating with Asana's MCP server](https://developers.asana.com/docs/integrating-with-asanas-mcp-server)
- [Connecting MCP clients to Asana's V2 server (Claude Code)](https://developers.asana.com/docs/connecting-mcp-clients-to-asanas-v2-server)
