---
description: Set up the Asana V2 MCP server connection (one-time OAuth app + claude mcp add)
argument-hint: "[client_id]"
---

The user wants to connect Claude Code to Asana's V2 MCP server. Guide them through the one-time setup below. Do NOT run `claude mcp add` yourself: `--client-secret` opens a hidden prompt that needs a real TTY, so the user must run the command in their own terminal.

Their Asana OAuth Client ID (if provided): `$1`

Print these steps clearly, substituting the Client ID into the command if `$1` is non-empty (otherwise leave the `YOUR_CLIENT_ID` placeholder):

## Step 1 — Create an Asana OAuth app (one time)

1. Open the Asana developer console: https://app.asana.com/0/my-apps
2. Create a new app.
3. Under **OAuth**, add this exact **Redirect URL**:
   ```
   http://localhost:8080/callback
   ```
4. Copy the **Client ID** and **Client Secret**.

Note: `localhost` is correct — Claude Code is a local client and catches the OAuth callback on your own machine. Asana's V2 server does not support Dynamic Client Registration, so you must bring your own client_id + client_secret.
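
Because the callback lands on your own machine, port 8080 needs to be free when you authenticate. Here is a minimal optional check, assuming `bash` is installed (it uses bash's `/dev/tcp` redirection); the variable names are illustrative only:

```bash
# Illustrative variable: the port from the redirect URL above.
CALLBACK_PORT=8080

# Try to open a TCP connection to localhost on that port.
# Success means something is already listening; failure suggests it is free.
# Assumption: bash is available, so this also works when pasted into zsh or sh.
if PORT="$CALLBACK_PORT" bash -c 'exec 3<>"/dev/tcp/localhost/${PORT}"' 2>/dev/null; then
  port_status="in use"
else
  port_status="free"
fi

echo "Port ${CALLBACK_PORT} is ${port_status}"
```

If the port is in use, stop the other process, or pick a different port and use it in both the Redirect URL and `--callback-port`.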

## Step 2 — Add the server (run this in YOUR terminal)

```bash
claude mcp add --transport http \
  --client-id YOUR_CLIENT_ID --client-secret \
  --callback-port 8080 \
  asana https://mcp.asana.com/v2/mcp
```

- `--client-secret` (passed with no value) triggers a hidden prompt; paste the Client Secret there. It is stored in your OS keychain.
- `--callback-port` must match the port in the Redirect URL you registered (`8080` in `http://localhost:8080/callback`).
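
One way to keep the two ports in sync is to derive the port from the Redirect URL itself. This sketch only prints the command so you can review it before running it; `ASANA_CLIENT_ID` is a hypothetical environment variable used for illustration, and the URL is assumed to contain an explicit port:

```bash
# The exact Redirect URL registered in the Asana developer console.
REDIRECT_URL="http://localhost:8080/callback"

# Hypothetical variable: fall back to the placeholder when unset or empty.
client_id="${ASANA_CLIENT_ID:-YOUR_CLIENT_ID}"

# Assumption: the URL has the form scheme://host:port/path.
port="${REDIRECT_URL##*:}"   # drop everything through the last colon: 8080/callback
port="${port%%/*}"           # drop the path: 8080

# Build and print the command; it is not executed here.
cmd="claude mcp add --transport http --client-id ${client_id} --client-secret --callback-port ${port} asana https://mcp.asana.com/v2/mcp"
echo "$cmd"
```

The secret is deliberately left out of the printed command, so it only ever goes through the hidden prompt and stays out of your shell history.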

## Step 3 — Authenticate & verify

1. On first use, Claude Code opens Asana's consent page in your browser; approve the request.
2. Run `/mcp` and confirm `asana` shows as **connected**.
3. Test it: ask "list my Asana workspaces".
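
You can also check from your terminal that the server entry was saved. A minimal sketch using `claude mcp get`; `check_asana` is a hypothetical helper:

```bash
# Hypothetical helper: show the saved configuration for the "asana" server.
check_asana() {
  if ! command -v claude >/dev/null 2>&1; then
    echo "claude CLI not found on PATH"
    return 1
  fi
  claude mcp get asana
}

check_asana
```

`/mcp` inside Claude Code remains the place to confirm `asana` shows as **connected**.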

After printing the steps, offer to help troubleshoot if they hit `invalid_redirect_uri` (the Redirect URL or port does not match the registered one) or `invalid_client` (wrong Client ID or Client Secret).
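
That triage can be sketched as a small lookup from error code to likely fix. `asana_oauth_hint` is a hypothetical helper, and the suggested fixes (including `claude mcp remove asana` before re-adding) are assumptions about the common causes, not an exhaustive list:

```bash
# Hypothetical helper: print a likely fix for an OAuth error message.
asana_oauth_hint() {
  case "$*" in
    *invalid_redirect_uri*)
      # Assumption: the registered URL and --callback-port disagree.
      echo "Register exactly http://localhost:8080/callback and use --callback-port 8080." ;;
    *invalid_client*)
      # Assumption: removing and re-adding lets the user re-enter credentials.
      echo "Run 'claude mcp remove asana', then repeat Step 2 with the correct Client ID and Client Secret." ;;
    *)
      echo "Unrecognized error; ask the user for the full message." ;;
  esac
}

asana_oauth_hint "error=invalid_client"
```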
